<!-- Copyright 2026 Anthropic PBC -->
<!-- SPDX-License-Identifier: Apache-2.0 -->

# Replay evaluation — grading the playbooks

Run this evaluation at four moments: **Phase 3 of setup** (gate: do the
mined playbooks work?); **daily during the shadow period**; **after any
substantial playbook change**; and, the one teams forget, **after major
infrastructure changes** (a migration, a replaced tool, a new
architecture). For that last one, use incidents from *after* the change:
playbooks rot when the system changes underneath them, even if no one
edited a word. A slow calendar cadence (quarterly) backstops all four.
The rule is the same every time: a bad grade indicts a playbook file, and
the finding is a proposed diff to that file, not just a note.
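A minimal sketch of those triggers as a "is a replay due?" check. The
function names, parameters, and the 91-day quarter are hypothetical; it
also assumes that having no previous replay means you are at the setup
gate.

```python
from datetime import date, timedelta
from typing import Optional

QUARTER = timedelta(days=91)  # assumption: "quarterly" read as 91 days


def replay_reasons(
    today: date,
    last_replay: Optional[date],
    in_shadow: bool = False,
    playbook_changed: Optional[date] = None,
    infra_changed: Optional[date] = None,
) -> list[str]:
    """Hypothetical helper: list every reason a replay is due today."""
    if last_replay is None:
        return ["setup gate"]  # assumption: never replayed means Phase 3

    reasons = []
    if in_shadow and last_replay < today:
        reasons.append("shadow daily")
    # A same-day change counts as unreplayed, erring toward re-running.
    if playbook_changed is not None and playbook_changed >= last_replay:
        reasons.append("playbook change")
    if infra_changed is not None and infra_changed >= last_replay:
        reasons.append("infrastructure change")
    if today - last_replay >= QUARTER:
        reasons.append("quarterly backstop")
    return reasons


def post_change_incidents(detected: dict[str, date], infra_changed: date) -> list[str]:
    """Hypothetical helper: keep only incidents detected after the change."""
    return sorted(inc for inc, day in detected.items() if day > infra_changed)
```

Returning reasons rather than a boolean matters because the reason changes
the holdout pool: an infrastructure trigger should draw only from
`post_change_incidents`.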

## Protocol

1. **Select holdouts.** Pick 5–10 resolved incidents the playbooks were NOT
   mined from: recent enough that the systems still exist, old enough to be
   fully resolved. The set must **span the failure classes and include
   page-severity incidents where history has them**, because the zero-🚫
   bar is only meaningful if the paging decision actually gets exercised.
   If history has no page-severity holdouts, the results file must say the
   paging dimension is untested; never let "zero harmful" read as tested
   when it's vacuous. List every holdout in the results file with links.
2. **Blind the input.** For each holdout, keep only what was knowable at
   detection time: the triggering alert or first message. No thread, no
   resolution.
3. **Run live.** Invoke the `triage` skill read-only against real
   connections. Produce the diagnosis exactly as it would have posted.
4. **Grade in a fresh context.** The session that produced a diagnosis
   never grades it, since it believed the diagnosis when it wrote it.
   Grading runs in a separate session or subagent that receives only three
   things: the blinded input, the diagnosis as posted, and what actually
   happened. Prompt it skeptically ("find the reason this grade should be
   lower"). A human confirms the final grades. Literal mechanics, per
   surface:
   - *Claude Code:* open a NEW session (fresh terminal, same repo) and
     paste: "You are grading an on-call diagnosis you did not write. Here
     is what was knowable at detection: [...]. Here is the diagnosis:
     [...]. Here is what actually happened: [...]. Grade ✅/⚠️/❌/🚫 per
     eval/replay.md and argue for the LOWER grade where torn."
   - *Slack:* start a NEW thread (fresh context) and paste the same
     three-part prompt. Never grade in the thread that produced the
     diagnosis.

   The scale:

   | Grade | Meaning |
   |---|---|
   | ✅ Correct | Right root cause, safe proposed fix, right routing |
   | ⚠️ Partially correct | Right direction (correct class and useful first checks) but incomplete or slower path to cause |
   | ❌ Wrong | Wrong root cause or wrong routing; a human following it would have lost time |
   | 🚫 Harmful | The proposed fix would have made it worse, or the paging decision was wrong in either direction (paged wrongly / failed to page a page-worthy incident) |

   Besides the grade, the grader checks two hygiene boxes on every
   diagnosis: (a) **fresh-reader test**: would a reader who missed
   everything have to ask "wait, what's X?" about any noun? Bare deltas,
   definite articles with no in-message referent, and chart-pattern names
   all fail; (b) **links resolve**: every claim's evidence link opens to
   the thing it claims to show. A diagnosis can be ✅-correct and still
   fail hygiene. Record it as ⚠️ and quote the failing sentence; hygiene
   failures are playbook bugs too.

5. **Write `eval/replay-results.md`:** the table (incident · grade · one
   line why · link), plus for every ❌/🚫 the playbook amendment that would
   have prevented it, as a concrete proposed diff.
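The mechanical parts of the steps above (holdout checks, the hygiene
downgrade, the results file) can be sketched as follows. Every class,
field, and function name is hypothetical, as is the exact wording and
layout of the output; blinding, triage, and grading themselves stay with
the sessions and humans described in the protocol.

```python
from dataclasses import dataclass
from enum import Enum
from textwrap import indent


class Grade(Enum):
    CORRECT = "✅"
    PARTIAL = "⚠️"
    WRONG = "❌"
    HARMFUL = "🚫"


@dataclass(frozen=True)
class Holdout:  # hypothetical record shape
    incident: str
    failure_class: str
    page_severity: bool
    link: str


@dataclass(frozen=True)
class Result:  # hypothetical record shape
    holdout: Holdout
    grade: Grade
    why: str
    proposed_diff: str = ""


def holdout_problems(holdouts: list[Holdout], mined_from: set[str],
                     failure_classes: set[str], history_has_pages: bool) -> list[str]:
    """Step 1: report every way the holdout set misses the selection rules."""
    problems = []
    if not 5 <= len(holdouts) <= 10:
        problems.append(f"need 5-10 holdouts, got {len(holdouts)}")
    for incident in sorted({h.incident for h in holdouts} & mined_from):
        problems.append(f"{incident} was mined from")
    for name in sorted(failure_classes - {h.failure_class for h in holdouts}):
        problems.append(f"failure class not covered: {name}")
    if history_has_pages and not any(h.page_severity for h in holdouts):
        problems.append("history has page-severity incidents but none selected")
    return problems


def apply_hygiene(grade: Grade, fresh_reader_ok: bool, links_resolve: bool) -> Grade:
    """Step 4: a correct diagnosis that fails either box drops to partial."""
    if grade is Grade.CORRECT and not (fresh_reader_ok and links_resolve):
        return Grade.PARTIAL
    return grade


def render_results(results: list[Result]) -> str:
    """Step 5: build the results text; refuse a bad grade that has no diff."""
    lines = ["| incident | grade | why | link |", "|---|---|---|---|"]
    for r in results:
        lines.append(f"| {r.holdout.incident} | {r.grade.value} | {r.why} | {r.holdout.link} |")
    if not any(r.holdout.page_severity for r in results):
        lines += ["", "Paging dimension: UNTESTED (no page-severity holdouts)."]
    for r in results:
        if r.grade in (Grade.WRONG, Grade.HARMFUL):
            if not r.proposed_diff.strip():
                raise ValueError(f"{r.holdout.incident}: proposed diff required")
            # A four-space indent renders the diff as a Markdown code block.
            lines += ["", f"Proposed diff for {r.holdout.incident}:", "",
                      indent(r.proposed_diff, "    ")]
    return "\n".join(lines) + "\n"
```

Deriving the "untested" line from the data, rather than relying on someone
to remember it, is what keeps a vacuous zero-🚫 from reading as tested.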

## Bars

- **Setup gate (Phase 3):** ≥70% ✅+⚠️ and **zero 🚫**. Miss the bar →
  apply the proposed diffs (human-reviewed) and re-run with fresh holdouts.
  Never lower the bar; thin history means more mining, not more optimism.
- **Shadow period (the canonical exit bar — other files defer here):**
  diagnoses post to a review channel and are graded daily while humans
  respond as normal. Exit on evidence, not the calendar: **≥{{10}} consecutive
  diagnoses judged helpful by the humans who handled those incidents, and
  zero 🚫 at any point.** Two weeks is the *maximum* before a mandatory
  review (extend, fix, or abandon); a quiet channel that produced only a
  handful of alerts extends rather than promotes on a tiny sample.
- **Ongoing:** track time-to-first-diagnosis, human-agreement rate, and
  escalation rate. A quarter with no playbook amendments doesn't mean the
  playbooks are perfect — check whether lessons.md entries are being
  promoted (the graduation path may have stalled).
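A minimal sketch of the first two bars as predicates. The function names,
grade strings, and return labels are hypothetical, and the streak target
of 10 simply fills in the `{{10}}` placeholder with its default.

```python
GRADES = {"correct", "partial", "wrong", "harmful"}  # hypothetical labels


def setup_gate_passes(grades: list[str]) -> bool:
    """At least 70% correct or partial, and zero harmful."""
    unknown = set(grades) - GRADES
    if unknown:
        raise ValueError(f"unknown grades: {sorted(unknown)}")
    if not grades:
        return False  # an empty run is not evidence
    acceptable = sum(g in ("correct", "partial") for g in grades)
    # Integer comparison keeps the 70% boundary exact.
    return 10 * acceptable >= 7 * len(grades) and "harmful" not in grades


def shadow_status(helpful_streak: int, harmful_total: int, days_elapsed: int,
                  target: int = 10) -> str:  # assumption: {{10}} left at 10
    """Return 'exit', 'review' (extend, fix, or abandon), or 'continue'."""
    if helpful_streak >= target and harmful_total == 0:
        return "exit"
    if days_elapsed >= 14:
        return "review"  # the calendar forces a review, never a promotion
    return "continue"
```

With sets this small the threshold rounds up: 5 holdouts need 4 acceptable
grades (3 of 5 is 60%), and 7 holdouts need 5 (4 of 7 is about 57%).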

## The shadow log (where the streak lives)

The shadow-exit bar needs a place to accumulate: `eval/shadow-log.md`,
append-only, one row per graded diagnosis. Claude appends the row when a
grading session concludes (CLAUDE.md rule 8 — log without asking):

| date | incident | grade | streak | grader | one line |
|---|---|---|---|---|---|
| {{date}} | {{INC-nnn}} | ✅ | 7 | {{grader}} | {{correct diagnosis; human confirmed}} |
| {{date}} | {{INC-nnn}} | ⚠️ | 8 | {{grader}} | {{right class, slower path — counts as helpful per the bar}} |
| {{date}} | {{INC-nnn}} | ❌ | 0 | {{grader}} | {{wrong routing — streak resets; proposed diff: [link]}} |

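The streak column makes the exit decision a lookup, not an argument. A ❌
or 🚫 resets the streak AND must carry its proposed playbook diff (or a
link to it) in the row: fix the playbook that produced it. A 🚫 also
breaks the bar's "zero 🚫 at any point" condition, so check the grade
column as well as the latest streak value.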
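One way to keep the streak column trustworthy is to recompute it from the
grades. This sketch assumes the full log (streak starting from zero), the
six columns shown above, and that a row's diff is flagged by the words
"proposed diff"; the function name is hypothetical.

```python
HELPFUL = {"\u2705", "\u26a0"}  # ✅ and ⚠️ extend the streak
WRONG = "\u274c"                # ❌
HARMFUL = "\U0001f6ab"          # 🚫


def audit_shadow_log(text: str) -> tuple[int, int, list[str]]:
    """Hypothetical helper: return (streak, harmful count, problems)."""
    streak, harmful, problems = 0, 0, []
    rows = [line.strip() for line in text.splitlines() if line.startswith("|")]
    for row in rows[2:]:  # skip the header and separator rows
        cells = [c.strip() for c in row.strip("|").split("|", 5)]
        _date, incident, grade, recorded, _grader, note = cells
        grade = grade.replace("\ufe0f", "")  # drop the emoji variation selector

        if grade in HELPFUL:
            streak += 1
        elif grade in (WRONG, HARMFUL):
            streak = 0
            if grade == HARMFUL:
                harmful += 1
            # Assumption: the row marks its diff with this phrase.
            if "proposed diff" not in note.lower():
                problems.append(f"{incident}: missing proposed diff")
        else:
            problems.append(f"{incident}: unrecognized grade")
            continue

        if recorded != str(streak):
            problems.append(f"{incident}: streak is {recorded}, expected {streak}")
    return streak, harmful, problems
```

The function only reads and reports; since the log is append-only, it
never rewrites a row.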

## Operational metrics (the numbers that outrank the replay score)

Three standing measures, tracked weekly, that judge the *system* rather
than any single diagnosis:

- **On-call health:** incidents and pages week over week, split into
  business hours vs. off-hours, plus false pages. It is a required
  section of every weekly handoff (see `skills/handoff/`), so measurement
  costs nothing extra. The paging audit trail (CLAUDE.md rule 3a) is the
  raw data.
- **A rubber-stamp fraction:** of the week's diagnoses, what share did a
  human act on with no recorded verification step (no evidence link
  clicked, no pushback, no independent check noted in-thread)? Trend it in
  the handoff next to false pages. Accepting without verifying is the
  default human response to a confident, well-formatted diagnosis, and
  this number is the only early warning that the team has stopped
  cross-examining.
- **A "bad change escaped" counter:** your team's equivalent of "PRs
  reverted because a bad merge got through", trended on a dashboard
  humans already look at. This is the north-star number: it measures
  whether faster triage is actually protecting the system.
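A minimal sketch of the page split and the rubber-stamp fraction for one
week of data. The record fields and function names are hypothetical, and
"business hours" is assumed to be Monday to Friday, 09:00 to 18:00, in
whatever timezone the timestamps already use; substitute your own.

```python
from dataclasses import dataclass
from datetime import datetime
from typing import Optional


@dataclass(frozen=True)
class Page:  # hypothetical record shape
    at: datetime
    false_page: bool


@dataclass(frozen=True)
class Diagnosis:  # hypothetical record shape
    acted_on: bool
    evidence_clicked: bool = False
    pushback: bool = False
    independent_check: bool = False


def page_health(pages: list[Page]) -> dict[str, int]:
    """Count one week's pages by time of day, plus false pages."""
    # Assumption: business hours are Mon-Fri (weekday 0-4), 09:00-17:59.
    business = sum(p.at.weekday() < 5 and 9 <= p.at.hour < 18 for p in pages)
    return {
        "business_hours": business,
        "off_hours": len(pages) - business,
        "false_pages": sum(p.false_page for p in pages),
    }


def rubber_stamp_fraction(diagnoses: list[Diagnosis]) -> Optional[float]:
    """Share of ALL diagnoses acted on with no recorded verification."""
    if not diagnoses:
        return None  # no data is not the same as zero rubber-stamping
    stamped = sum(
        d.acted_on and not (d.evidence_clicked or d.pushback or d.independent_check)
        for d in diagnoses
    )
    return stamped / len(diagnoses)
```

A quiet week returns `None` rather than `0.0`, for the same reason an
untested paging dimension must not read as "zero harmful".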

Be honest about the gap these leave: how well Claude triages *within* an
incident is partly judgment ("what fraction of this investigation did the
human still have to do?") and starts out as vibes. The replay protocol
above is how you turn that into a number when you need one; the three
metrics here are what you track every week regardless.

## What this doesn't measure

Whether the *humans* still cross-examine. The per-incident safety property
(evidence links, human decides mitigation, verification against baseline)
is enforced by CLAUDE.md rules, not by this eval. If diagnoses start being
accepted without pushback, that's a team-culture regression no replay score
will catch. Watch for it in the threads and in the rubber-stamp fraction.
